# claude-docs

Connects Claude to [Claude Docs](https://support.claude.com/en/articles/16923645-get-started-with-claude-docs).
Once connected, any request for a document meant for other people, such as a spec, a proposal, or a
write-up of a plan, goes to Claude Docs. Claude gives you the link once the doc is drafted.
